Chapter 08

Appendix

Project-level CLAUDE.md structure example

# Project Feline - Cloud Task Scheduler

## Development Environment
- Use Node.js 18+ with nvm for version management
- Run `npm run setup` for initial environment configuration
- All database changes require migration files in `/migrations`

## Claude Code Guidelines
- Always run tests before committing: `npm test`
- Use TypeScript for all new modules
- Follow our API naming convention: `/api/v2/tasks/{resource}`
- Security: Never commit API keys or database credentials in code

## Architecture Notes
- Task scheduling uses Redis queues for job management
- All external API calls must include retry logic and timeouts
- Database queries should use connection pooling for performance

## Current Sprint Focus
- Implementing distributed task execution
- Focus on fault-tolerance and recovery patterns
- All scheduling logic requires unit tests + integration tests
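
The architecture rule that external API calls need retry logic and timeouts could be satisfied by a small wrapper. This is a minimal sketch in plain JavaScript, assuming Node.js 18+; the name withRetry, the default values, and the choice of exponential backoff are illustrative assumptions, not part of Project Feline.

```javascript
// Hypothetical helper: names and default values are assumptions.
const sleep = (ms) => new Promise((resolve) => setTimeout(resolve, ms));

async function withRetry(operation, { attempts = 3, timeoutMs = 5000, baseDelayMs = 200 } = {}) {
  let lastError;
  for (let attempt = 0; attempt < attempts; attempt++) {
    // Each attempt gets its own abort signal and its own timer.
    const controller = new AbortController();
    const timer = setTimeout(() => controller.abort(), timeoutMs);
    try {
      return await operation(controller.signal);
    } catch (error) {
      lastError = error;
    } finally {
      clearTimeout(timer);
    }
    // Exponential backoff: the delay doubles after each failed attempt.
    if (attempt < attempts - 1) {
      await sleep(baseDelayMs * 2 ** attempt);
    }
  }
  throw lastError;
}

module.exports = { withRetry };
```

The timeout only takes effect if the operation honors the signal, as in withRetry((signal) => fetch(url, { signal })). Because fetch does not reject on HTTP error statuses, the operation should throw when response.ok is false, and retries are safest for idempotent requests.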

Test-driven development with Claude Code: User authentication system example

Step 1: Define requirements with Claude Code

# Terminal command to Claude Code

claude-code --task "Create comprehensive tests for a user authentication system with registration, login, password reset, and JWT token management"

Claude Code response

# tests/test_auth_system.py
import pytest
import jwt
from datetime import datetime, timedelta
from unittest.mock import Mock, patch
from auth_system import AuthSystem, User, AuthenticationError, ValidationError

class TestUserAuthentication:
    @pytest.fixture
    def auth_system(self):
        return AuthSystem(secret_key="test_secret", db_connection=Mock())

    @pytest.fixture
    def valid_user_data(self):
        return {
            "email": "user@example.com",
            "password": "SecurePass123!",
            "confirm_password": "SecurePass123!"
        }

    # Registration Tests
    def test_register_user_success(self, auth_system, valid_user_data):
        """Test successful user registration"""
        with patch.object(auth_system.db, 'user_exists', return_value=False):
            with patch.object(auth_system.db, 'create_user', return_value=True):
                result = auth_system.register(**valid_user_data)
                assert result['success'] == True
                assert result['user_id'] is not None
                assert result['message'] == "User registered successfully"

    def test_register_user_duplicate_email(self, auth_system, valid_user_data):
        """Test registration with existing email"""
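        with patch.object(auth_system.db, 'user_exists', return_value=True):
            with pytest.raises(ValidationError) as exc_info:
                auth_system.register(**valid_user_data)
            assert "Email already registered" in str(exc_info.value)
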
    def test_register_invalid_email_format(self, auth_system):
        """Test registration with invalid email format"""
        invalid_data = {
            "email": "invalid-email",
            "password": "SecurePass123!",
            "confirm_password": "SecurePass123!"
        }
        with pytest.raises(ValidationError) as exc_info:
            auth_system.register(**invalid_data)
        assert "Invalid email format" in str(exc_info.value)

    def test_register_weak_password(self, auth_system):
        """Test registration with weak password"""
        weak_password_data = {
            "email": "user@example.com",
            "password": "123",
            "confirm_password": "123"
        }
        with pytest.raises(ValidationError) as exc_info:
            auth_system.register(**weak_password_data)
        assert "Password must be at least 8 characters" in str(exc_info.value)

    # Login Tests
    def test_login_success(self, auth_system):
        """Test successful login with valid credentials"""
        mock_user = Mock()
        mock_user.id = 1
        mock_user.email = "user@example.com"
        mock_user.password_hash = "$2b$12$hashed_password"

        with patch.object(auth_system.db, 'get_user_by_email', return_value=mock_user):
            with patch.object(auth_system, '_verify_password', return_value=True):
                result = auth_system.login("user@example.com", "correct_password")
                assert result['success'] == True
                assert 'access_token' in result
                assert 'refresh_token' in result
                assert result['user']['email'] == "user@example.com"

    def test_login_invalid_credentials(self, auth_system):
        """Test login with invalid credentials"""
        with patch.object(auth_system.db, 'get_user_by_email', return_value=None):
            with pytest.raises(AuthenticationError) as exc_info:
                auth_system.login("nonexistent@example.com", "any_password")
            assert "Invalid credentials" in str(exc_info.value)

    def test_login_wrong_password(self, auth_system):
        """Test login with correct email but wrong password"""
        mock_user = Mock()
        mock_user.email = "user@example.com"

        with patch.object(auth_system.db, 'get_user_by_email', return_value=mock_user):
            with patch.object(auth_system, '_verify_password', return_value=False):
                with pytest.raises(AuthenticationError) as exc_info:
                    auth_system.login("user@example.com", "wrong_password")
                assert "Invalid credentials" in str(exc_info.value)

    # JWT Token Tests
    def test_generate_access_token(self, auth_system):
        """Test JWT access token generation"""
        user_id = 1
        token = auth_system.generate_access_token(user_id)

        decoded = jwt.decode(token, "test_secret", algorithms=["HS256"])
        assert decoded['user_id'] == user_id
        assert decoded['type'] == 'access'
        assert 'exp' in decoded

    def test_verify_valid_token(self, auth_system):
        """Test verification of valid JWT token"""
        user_id = 1
        token = auth_system.generate_access_token(user_id)

        result = auth_system.verify_token(token)
        assert result['valid'] == True
        assert result['user_id'] == user_id

    def test_verify_expired_token(self, auth_system):
        """Test verification of expired JWT token"""
        # Create a token that expired one hour ago
        payload = {
            'user_id': 1,
            'type': 'access',
            'exp': datetime.utcnow() - timedelta(hours=1)
        }
        expired_token = jwt.encode(payload, "test_secret", algorithm="HS256")
        result = auth_system.verify_token(expired_token)
        assert result['valid'] == False
        assert result['error'] == 'Token expired'

    # Password Reset Tests
    def test_request_password_reset(self, auth_system):
        """Test password reset request"""
        mock_user = Mock()
        mock_user.id = 1
        mock_user.email = "user@example.com"

        with patch.object(auth_system.db, 'get_user_by_email', return_value=mock_user):
            with patch.object(auth_system, '_send_reset_email') as mock_send:
                result = auth_system.request_password_reset("user@example.com")
                assert result['success'] == True
                mock_send.assert_called_once()

    def test_reset_password_success(self, auth_system):
        """Test successful password reset with valid token"""
        reset_token = "valid_reset_token"
        new_password = "NewSecurePass123!"

        with patch.object(auth_system, '_verify_reset_token', return_value={'valid': True, 'user_id': 1}):
            with patch.object(auth_system.db, 'update_password', return_value=True):
                result = auth_system.reset_password(reset_token, new_password)
                assert result['success'] == True
                assert result['message'] == "Password reset successfully"

Step 2: Run tests (they should fail)

# Run the tests - they will fail because implementation doesn't exist yet
pytest tests/test_auth_system.py -v

# Expected output: All tests fail with ImportError or similar

Step 3: Generate implementation with Claude Code

claude-code --task "Implement the AuthSystem class to pass all the existing tests. Focus on security best practices for password hashing and JWT token management."

Claude Code response

# auth_system.py
import bcrypt
import jwt
import re
from datetime import datetime, timedelta
from typing import Dict, Optional, Any
import secrets
import smtplib
from email.mime.text import MIMEText

class AuthenticationError(Exception):
    """Raised when authentication fails"""
    pass

class ValidationError(Exception):
    """Raised when input validation fails"""
    pass

class User:
    def __init__(self, id: int, email: str, password_hash: str):
        self.id = id
        self.email = email
        self.password_hash = password_hash

class AuthSystem:
    def __init__(self, secret_key: str, db_connection,
                 access_token_expire_hours: int = 1,
                 refresh_token_expire_days: int = 30):
        self.secret_key = secret_key
        self.db = db_connection
        self.access_token_expire_hours = access_token_expire_hours
        self.refresh_token_expire_days = refresh_token_expire_days

        # Password requirements
        self.min_password_length = 8
        self.password_pattern = r'^(?=.*[a-z])(?=.*[A-Z])(?=.*\d)(?=.*[@$!%*?&])[A-Za-z\d@$!%*?&]'

    def register(self, email: str, password: str, confirm_password: str) -> Dict[str, Any]:
        """Register a new user"""
        # Validate input
        self._validate_registration_input(email, password, confirm_password)

        # Check if user already exists
        if self.db.user_exists(email):
            raise ValidationError("Email already registered")

        # Hash password
        password_hash = bcrypt.hashpw(password.encode('utf-8'), bcrypt.gensalt()).decode('utf-8')

        # Create user in database
        user_id = self.db.create_user(email, password_hash)

        return {
            'success': True,
            'user_id': user_id,
            'message': 'User registered successfully'
        }

    def login(self, email: str, password: str) -> Dict[str, Any]:
        """Authenticate user and return tokens"""
        # Get user from database
        user = self.db.get_user_by_email(email)
        if not user:
            raise AuthenticationError("Invalid credentials")

        # Verify password
        if not self._verify_password(password, user.password_hash):
            raise AuthenticationError("Invalid credentials")

        # Generate tokens
        access_token = self.generate_access_token(user.id)
        refresh_token = self.generate_refresh_token(user.id)

        return {
            'success': True,
            'access_token': access_token,
            'refresh_token': refresh_token,
            'user': {
                'id': user.id,
                'email': user.email
            }
        }

    def generate_access_token(self, user_id: int) -> str:
        """Generate JWT access token"""
        payload = {
            'user_id': user_id,
            'type': 'access',
            'exp': datetime.utcnow() + timedelta(hours=self.access_token_expire_hours),
            'iat': datetime.utcnow()
        }
        return jwt.encode(payload, self.secret_key, algorithm='HS256')

    def generate_refresh_token(self, user_id: int) -> str:
        """Generate JWT refresh token"""
        payload = {
            'user_id': user_id,
            'type': 'refresh',
            'exp': datetime.utcnow() + timedelta(days=self.refresh_token_expire_days),
            'iat': datetime.utcnow()
        }
        return jwt.encode(payload, self.secret_key, algorithm='HS256')

    def verify_token(self, token: str) -> Dict[str, Any]:
        """Verify JWT token"""
        try:
            payload = jwt.decode(token, self.secret_key, algorithms=['HS256'])
            return {
                'valid': True,
                'user_id': payload['user_id'],
                'type': payload['type']
            }
        except jwt.ExpiredSignatureError:
            return {'valid': False, 'error': 'Token expired'}
        except jwt.InvalidTokenError:
            return {'valid': False, 'error': 'Invalid token'}

    def request_password_reset(self, email: str) -> Dict[str, Any]:
        """Request password reset"""
        user = self.db.get_user_by_email(email)
        if not user:
            # Don't reveal if email exists or not
            return {'success': True, 'message': 'Reset instructions sent if email exists'}

        # Generate reset token
        reset_token = self._generate_reset_token(user.id)

        # Send reset email
        self._send_reset_email(user.email, reset_token)

        return {'success': True, 'message': 'Reset instructions sent'}

    def reset_password(self, reset_token: str, new_password: str) -> Dict[str, Any]:
        """Reset user password with token"""
        # Verify reset token
        token_data = self._verify_reset_token(reset_token)
        if not token_data['valid']:
            raise AuthenticationError("Invalid or expired reset token")

        # Validate new password
        self._validate_password(new_password)

        # Hash new password
        password_hash = bcrypt.hashpw(new_password.encode('utf-8'), bcrypt.gensalt()).decode('utf-8')

        # Update password in database
        self.db.update_password(token_data['user_id'], password_hash)

        return {'success': True, 'message': 'Password reset successfully'}

    def _validate_registration_input(self, email: str, password: str, confirm_password: str):
        """Validate registration input"""
        if not self._is_valid_email(email):
            raise ValidationError("Invalid email format")

        if password != confirm_password:
            raise ValidationError("Passwords do not match")

        self._validate_password(password)

    def _validate_password(self, password: str):
        """Validate password strength"""
        if len(password) < self.min_password_length:
            raise ValidationError(f"Password must be at least {self.min_password_length} characters")

        if not re.match(self.password_pattern, password):
            raise ValidationError("Password must contain uppercase, lowercase, digit, and special character")

    def _is_valid_email(self, email: str) -> bool:
        """Validate email format"""
        pattern = r'^[a-zA-Z0-9._%+-]+@[a-zA-Z0-9.-]+\.[a-zA-Z]{2,}$'
        return bool(re.match(pattern, email))

    def _verify_password(self, password: str, password_hash: str) -> bool:
        """Verify password against hash"""
        return bcrypt.checkpw(password.encode('utf-8'), password_hash.encode('utf-8'))

    def _generate_reset_token(self, user_id: int) -> str:
        """Generate password reset token"""
        payload = {
            'user_id': user_id,
            'type': 'reset',
            'exp': datetime.utcnow() + timedelta(hours=1),  # 1 hour expiry
            'iat': datetime.utcnow()
        }
        return jwt.encode(payload, self.secret_key, algorithm='HS256')

    def _verify_reset_token(self, token: str) -> Dict[str, Any]:
        """Verify password reset token"""
        try:
            payload = jwt.decode(token, self.secret_key, algorithms=['HS256'])
            if payload['type'] != 'reset':
                return {'valid': False, 'error': 'Invalid token type'}
            return {'valid': True, 'user_id': payload['user_id']}
        except jwt.ExpiredSignatureError:
            return {'valid': False, 'error': 'Token expired'}
        except jwt.InvalidTokenError:
            return {'valid': False, 'error': 'Invalid token'}

    def _send_reset_email(self, email: str, reset_token: str):
        """Send password reset email"""
        # In production, implement actual email sending
        # For now, this is a placeholder
        pass

Step 4: Run tests again (green phase)

pytest tests/test_auth_system.py -v

# Expected output: All tests pass!

Step 5: Refactor and enhance with Claude Code

claude-code --task "Review the authentication system for security improvements, add rate limiting for login attempts, and enhance error handling. Maintain all existing test compatibility"

Content-rich prompt example

Define requirements with Claude Code

claude-code --task "Debug authentication failure in user dashboard - getting 500 errors on login attempts"

Environment information

  • Operating system: macOS Sonoma 14.2.1
  • Node.js version: v18.17.1
  • npm version: 9.8.1
  • Framework: Express.js v4.18.2
  • Database: PostgreSQL 15.3
  • Key dependencies:
    • jsonwebtoken: ^9.0.2
    • bcryptjs: ^2.4.3
    • pg: ^8.11.3
    • express-rate-limit: ^6.10.0

Full error information

Error: Authentication failed during login process
    at UserController.login (/Users/dev/myapp/controllers/userController.js:45)
    at Layer.handle [as handle_request] (/Users/dev/myapp/node_modules/express/lib/router/layer.js:95)
    at next (/Users/dev/myapp/node_modules/express/lib/router/route.js:144)
    at Route.dispatch (/Users/dev/myapp/node_modules/express/lib/router/route.js:114)
    at Layer.handle [as handle_request] (/Users/dev/myapp/node_modules/express/lib/router/layer.js:95)
    at /Users/dev/myapp/node_modules/express/lib/router/index.js:284
    at Function.process_params (/Users/dev/myapp/node_modules/express/lib/router/index.js:346)
    at next (/Users/dev/myapp/node_modules/express/lib/router/index.js:280)
    at /Users/dev/myapp/middleware/auth.js:23
    at Layer.handle [as handle_request] (/Users/dev/myapp/node_modules/express/lib/router/layer.js:95)

Database connection error in logs:
[2024-01-15 14:23:15] ERROR: connection to server at "localhost" (127.0.0.1), port 5432 failed: FATAL:  password authentication failed for user "myapp_user"
[2024-01-15 14:23:15] ERROR: Query execution failed - relation "users" does not exist

Browser console error

POST http://localhost:3000/api/auth/login 500 (Internal Server Error)
Uncaught (in promise) Error: Request failed with status code 500
    at createError (createError.js:16:1)
    at settle (settle.js:17:1)
    at XMLHttpRequest.onloadend (xhr.js:66:1)

Reproduction steps

  1. Start the application: npm run dev
  2. Navigate to http://localhost:3000/dashboard
  3. Enter credentials: testuser@example.com / password123
  4. Click "Sign In" button
  5. Observe 500 error in browser network tab
  6. Check terminal logs showing database connection failure

Expected vs. actual behavior

  • Expected: User successfully logs in, receives JWT token, and redirects to /dashboard with 200 status
  • Actual: Login attempt returns 500 status with "Authentication failed" message, user remains on login page

Relevant code files

controllers/userController.js (Login method causing error)

const bcrypt = require('bcryptjs');
const jwt = require('jsonwebtoken');
const User = require('../models/User');

exports.login = async (req, res) => {
  try {
    const { email, password } = req.body;

    // Find user by email
    const user = await User.findByEmail(email);
    if (!user) {
      return res.status(401).json({ message: 'Invalid credentials' });
    }

    // Verify password
    const isValidPassword = await bcrypt.compare(password, user.password_hash);
    if (!isValidPassword) {
      return res.status(401).json({ message: 'Invalid credentials' });
    }

    // Generate JWT token - LINE 45 WHERE ERROR OCCURS
    const token = jwt.sign(
      { userId: user.id, email: user.email },
      process.env.JWT_SECRET,
      { expiresIn: '24h' }
    );

    res.json({
      message: 'Login successful',
      token: token,
      user: { id: user.id, email: user.email }
    });

  } catch (error) {
    console.error('Login error:', error);
    res.status(500).json({ message: 'Authentication failed' });
  }
};

config/database.js (Database configuration)

const { Pool } = require('pg');

const pool = new Pool({
  user: process.env.DB_USER || 'myapp_user',
  host: process.env.DB_HOST || 'localhost',
  database: process.env.DB_NAME || 'myapp_db',
  password: process.env.DB_PASSWORD || 'defaultpassword',
  port: process.env.DB_PORT || 5432,
});

module.exports = pool;

Current .env file

NODE_ENV=development
PORT=3000
JWT_SECRET=your-secret-key-here
DB_USER=myapp_user
DB_HOST=localhost
DB_NAME=myapp_db
DB_PASSWORD=wrongpassword123
DB_PORT=5432
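
The fallback values in config/database.js can hide a variable that was never loaded. Node.js 18 does not read .env files on its own, and the key dependencies do not list a loader such as dotenv, so it may be worth ruling this out. A minimal sketch of a fail-fast startup check; the helper name requireEnv is hypothetical.

```javascript
// Hypothetical helper: throws at startup if any required variable is unset or empty.
function requireEnv(names, env = process.env) {
  const missing = names.filter((name) => !env[name]);
  if (missing.length > 0) {
    throw new Error(`Missing environment variables: ${missing.join(', ')}`);
  }
  // Return only the requested variables as a plain object.
  return Object.fromEntries(names.map((name) => [name, env[name]]));
}

module.exports = { requireEnv };
```

Calling requireEnv(['JWT_SECRET', 'DB_USER', 'DB_PASSWORD', 'DB_NAME']) before creating the pool would expose an unloaded file immediately, instead of as a 500 during login. It detects missing values only; a wrong password still has to be caught by the database.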

Database schema (users table)

CREATE TABLE users (
  id SERIAL PRIMARY KEY,
  email VARCHAR(255) UNIQUE NOT NULL,
  password_hash VARCHAR(255) NOT NULL,
  created_at TIMESTAMP DEFAULT CURRENT_TIMESTAMP,
  updated_at TIMESTAMP DEFAULT CURRENT_TIMESTAMP
);

Visual context

  • Login form UI: Standard email/password form with "Sign In" button
  • Network tab: Shows POST request to /api/auth/login returning 500 status
  • Console output: Application starts successfully on port 3000, but database connection fails immediately when login is attempted

Additional context

  • This worked fine yesterday before I updated some dependencies
  • PostgreSQL service is running (confirmed with brew services list)
  • Database exists and the users table has test data
  • Same issue occurs with different user accounts
  • Problem started after running npm update this morning

What I've tried

  1. Restarted PostgreSQL service
  2. Verified database credentials manually with psql
  3. Checked that users table exists and has data
  4. Cleared npm cache and reinstalled node_modules
  5. Rolled back to previous git commit - issue persists

Please help identify the root cause and provide a fix that addresses both the database connection issue and any potential problems in the authentication flow.
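
The two log lines in this prompt suggest separate problems: a rejected password stops the connection, while a missing relation can only be reported after a connection succeeds. One way to tell them apart is to inspect the error code, which pg sets to the PostgreSQL SQLSTATE for server errors. A minimal diagnostic sketch; the function names and hint wording are assumptions.

```javascript
// SQLSTATE codes from PostgreSQL, plus one Node.js socket error code.
// The hint wording is illustrative.
const HINTS = {
  '28P01': 'Password rejected: compare DB_USER and DB_PASSWORD with the server role',
  '3D000': 'Database does not exist: check DB_NAME',
  '42P01': 'Table not found: check DB_NAME, the schema search path, and migrations',
  ECONNREFUSED: 'Nothing is listening: check DB_HOST, DB_PORT, and the service status',
};

// Hypothetical helper: maps an error to a hint, falling back to its message.
function describeDbError(error) {
  return HINTS[error.code] ?? `Unclassified error: ${error.message}`;
}

// Hypothetical helper: one query exercises both the connection and the users table.
async function checkDatabase(pool) {
  try {
    await pool.query('SELECT 1 FROM users LIMIT 1');
    return { ok: true };
  } catch (error) {
    return { ok: false, hint: describeDbError(error) };
  }
}

module.exports = { checkDatabase, describeDbError };
```

Running checkDatabase against the pool exported by config/database.js tests the credentials the application actually uses, which may differ from the ones typed into psql.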

Well-structured prompt example

Comprehensive Claude Code prompt: Building a REST API for user management

claude-code --task "Build a complete REST API for user management with authentication, validation, and comprehensive testing"

Project requirements

Tech stack

  • Runtime: Node.js v18+ with Express.js framework
  • Database: PostgreSQL with raw SQL queries (no ORM)
  • Authentication: JWT tokens with refresh token support
  • Validation: Input validation and sanitization
  • Testing: Jest with supertest for API testing
  • Security: Rate limiting, password hashing (bcrypt), CORS
  • Documentation: OpenAPI/Swagger specification

Functional requirements

Core user operations

  • Runtime: Node.js v18+ with Express.js framework
  • Database: PostgreSQL with raw SQL queries (no ORM)
  • Authentication: JWT tokens with refresh token support
  • Validation: Input validation and sanitization
  • Testing: Jest with supertest for API testing
  • Security: Rate limiting, password hashing (bcrypt), CORS
  • Documentation: OpenAPI/Swagger specification

Expected API endpoints

POST   /api/auth/register          - Register new user
POST   /api/auth/login             - User login
POST   /api/auth/logout            - User logout
POST   /api/auth/refresh           - Refresh JWT token
POST   /api/auth/forgot-password   - Request password reset
POST   /api/auth/reset-password    - Reset password with token

GET    /api/users/profile          - Get current user profile
PUT    /api/users/profile          - Update current user profile
DELETE /api/users/profile          - Delete current user account
PUT    /api/users/change-password  - Change user password

GET    /api/admin/users            - List all users (admin only)
GET    /api/admin/users/:id        - Get specific user (admin only)
PUT    /api/admin/users/:id/status - Update user status (admin only)
DELETE /api/admin/users/:id        - Delete user (admin only)
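
The admin-only routes could share one authorization middleware. A minimal sketch, assuming an earlier authentication step has verified the JWT and set req.user; the name requireRole and the error codes are illustrative assumptions.

```javascript
// Hypothetical Express middleware factory. Assumes req.user is set upstream.
function requireRole(role) {
  return (req, res, next) => {
    // 401: the caller is not authenticated at all.
    if (!req.user) {
      return res.status(401).json({
        success: false,
        error: { code: 'UNAUTHENTICATED', message: 'Authentication required' },
      });
    }
    // 403: the caller is authenticated but lacks the required role.
    if (req.user.role !== role) {
      return res.status(403).json({
        success: false,
        error: { code: 'FORBIDDEN', message: 'Insufficient permissions' },
      });
    }
    return next();
  };
}

module.exports = { requireRole };
```

Mounting it once, as in app.use('/api/admin', authenticate, requireRole('admin')) with a hypothetical authenticate middleware registered before the admin routes, avoids repeating the check on each endpoint.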

Data model requirements

// User entity should include:
{
  id: "UUID primary key",
  email: "unique, validated email address",
  password_hash: "bcrypt hashed password",
  first_name: "required string, 2-50 characters",
  last_name: "required string, 2-50 characters",
  role: "enum: 'user' | 'admin', default 'user'",
  status: "enum: 'active' | 'inactive' | 'suspended', default 'active'",
  email_verified: "boolean, default false",
  last_login: "timestamp, nullable",
  created_at: "timestamp, auto-generated",
  updated_at: "timestamp, auto-updated"
}
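
The defaults in this model can be made concrete with a small constructor, paired with a serializer that keeps password_hash out of API responses. A minimal sketch; both function names and the lowercasing of email addresses are assumptions.

```javascript
const { randomUUID } = require('crypto');

// Hypothetical helper: applies the defaults from the data model.
function createUserRecord({ email, passwordHash, firstName, lastName }, now = new Date()) {
  return {
    id: randomUUID(),
    email: email.trim().toLowerCase(), // assumption: emails are case-insensitive
    password_hash: passwordHash,
    first_name: firstName,
    last_name: lastName,
    role: 'user',
    status: 'active',
    email_verified: false,
    last_login: null,
    created_at: now,
    updated_at: now,
  };
}

// Hypothetical helper: returns a copy of the user without the password hash.
function toPublicUser({ password_hash, ...publicFields }) {
  return publicFields;
}

module.exports = { createUserRecord, toPublicUser };
```

Because role and status are never read from the input, a registration request cannot grant itself admin access.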

Security requirements

  • Password strength validation (min 8 chars, uppercase, lowercase, number, special char)
  • Rate limiting: 5 login attempts per 15 minutes per IP
  • JWT tokens expire after 1 hour, refresh tokens after 7 days
  • Input sanitization against XSS and SQL injection
  • CORS configuration for frontend integration
  • Request logging for security auditing
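
The limit of 5 login attempts per 15 minutes per IP can be sketched as a sliding-window log. The requirement does not name an algorithm, so this choice, the name createLoginLimiter, and the injectable clock are assumptions.

```javascript
// Hypothetical in-memory limiter; the defaults mirror the requirement above.
function createLoginLimiter({ maxAttempts = 5, windowMs = 15 * 60 * 1000, now = Date.now } = {}) {
  const attemptsByIp = new Map(); // ip -> timestamps of allowed attempts

  return function allowAttempt(ip) {
    const current = now();
    // Keep only the attempts that are still inside the window.
    const recent = (attemptsByIp.get(ip) ?? []).filter((t) => t > current - windowMs);
    const allowed = recent.length < maxAttempts;
    if (allowed) {
      recent.push(current); // rejected attempts are not recorded
    }
    attemptsByIp.set(ip, recent);
    return allowed;
  };
}

module.exports = { createLoginLimiter };
```

A login handler would typically answer with HTTP 429 when allowAttempt(req.ip) returns false. This version keeps state in one process and never evicts idle IPs, so a multi-instance deployment would likely need a shared store instead.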

Validation requirements

  • Email format validation with proper regex
  • Required field validation for all inputs
  • Data type validation and length constraints
  • Duplicate email prevention
  • Password confirmation matching during registration
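
These rules could be combined into one validator that collects field-specific messages rather than stopping at the first failure. A minimal sketch; the function name, the confirm_password field, both patterns, and most of the message text are assumptions.

```javascript
// Assumed patterns: a deliberately loose email check, and the password rule
// (min 8 chars, uppercase, lowercase, number, special char).
const EMAIL_PATTERN = /^[^\s@]+@[^\s@]+\.[^\s@]+$/;
const PASSWORD_PATTERN = /^(?=.*[a-z])(?=.*[A-Z])(?=.*\d)(?=.*[^A-Za-z\d]).{8,}$/;

// Hypothetical helper: returns a list of { field, message }; empty means valid.
function validateRegistration(body) {
  const details = [];
  const fail = (field, message) => details.push({ field, message });
  const isString = (value) => typeof value === 'string';

  if (!isString(body.email) || !EMAIL_PATTERN.test(body.email)) {
    fail('email', 'Email format is invalid');
  }
  for (const field of ['first_name', 'last_name']) {
    const value = body[field];
    if (!isString(value) || value.length < 2 || value.length > 50) {
      fail(field, 'Must be a string of 2-50 characters');
    }
  }
  if (!isString(body.password) || !PASSWORD_PATTERN.test(body.password)) {
    fail('password', 'Password does not meet the strength requirements');
  }
  if (body.password !== body.confirm_password) {
    fail('confirm_password', 'Passwords do not match');
  }
  return details;
}

module.exports = { validateRegistration };
```

Duplicate emails are left out on purpose: a unique constraint in the database catches them reliably, whereas a check-then-insert in application code can race.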

Error handling

  • Consistent error response format across all endpoints
  • Appropriate HTTP status codes (200, 201, 400, 401, 403, 404, 409, 500)
  • Detailed error messages for development, generic for production
  • Request validation errors with field-specific messages

Expected response formats

// Success response format:
{
  "success": true,
  "data": {...},
  "message": "Operation completed successfully"
}

// Error response format:
{
  "success": false,
  "error": {
    "code": "VALIDATION_ERROR",
    "message": "Invalid input provided",
    "details": [
      {
        "field": "email",
        "message": "Email format is invalid"
      }
    ]
  }
}
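
One way to keep both formats consistent across endpoints is a success helper plus a single Express error-handling middleware, which also covers the rule of detailed messages in development and generic ones in production. A minimal sketch; ApiError, success, createErrorHandler, and the INTERNAL_ERROR code are hypothetical names.

```javascript
// Hypothetical error type for failures the API expects and can describe safely.
class ApiError extends Error {
  constructor(status, code, message, details = []) {
    super(message);
    this.status = status;
    this.code = code;
    this.details = details;
  }
}

// Builds the success response format.
function success(data, message = 'Operation completed successfully') {
  return { success: true, data, message };
}

function createErrorHandler(isProduction) {
  // Express treats middleware with four parameters as an error handler.
  return (err, req, res, next) => {
    if (res.headersSent) {
      return next(err); // too late to send a formatted response
    }
    const expected = err instanceof ApiError;
    // Hide the message of unexpected errors in production only.
    const message = expected || !isProduction ? err.message : 'Internal server error';
    return res.status(expected ? err.status : 500).json({
      success: false,
      error: {
        code: expected ? err.code : 'INTERNAL_ERROR',
        message,
        details: expected ? err.details : [],
      },
    });
  };
}

module.exports = { ApiError, success, createErrorHandler };
```

The handler is registered after all routes, for example with app.use(createErrorHandler(process.env.NODE_ENV === 'production')).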

Database schema

Create PostgreSQL tables with proper indexing, constraints, and relationships. Include migration scripts for easy setup.
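
A migration for the user entity might look like the following sketch, assuming PostgreSQL 13+ (for the built-in gen_random_uuid) and a connected pg client. The column types, the index on status, and the up function are assumptions.

```javascript
// Column types, lengths, and the index name are illustrative assumptions.
const UP_SQL = `
  CREATE TABLE users (
    id UUID PRIMARY KEY DEFAULT gen_random_uuid(),
    email VARCHAR(255) NOT NULL UNIQUE,
    password_hash VARCHAR(255) NOT NULL,
    first_name VARCHAR(50) NOT NULL CHECK (char_length(first_name) >= 2),
    last_name VARCHAR(50) NOT NULL CHECK (char_length(last_name) >= 2),
    role VARCHAR(10) NOT NULL DEFAULT 'user' CHECK (role IN ('user', 'admin')),
    status VARCHAR(10) NOT NULL DEFAULT 'active'
      CHECK (status IN ('active', 'inactive', 'suspended')),
    email_verified BOOLEAN NOT NULL DEFAULT FALSE,
    last_login TIMESTAMPTZ,
    created_at TIMESTAMPTZ NOT NULL DEFAULT now(),
    updated_at TIMESTAMPTZ NOT NULL DEFAULT now()
  );
  CREATE INDEX users_status_idx ON users (status);
`;

// Hypothetical migration entry point: applies everything or nothing.
async function up(client) {
  await client.query('BEGIN');
  try {
    await client.query(UP_SQL);
    await client.query('COMMIT');
  } catch (error) {
    await client.query('ROLLBACK');
    throw error;
  }
}

module.exports = { up };
```

The transaction needs a single client (from pool.connect()), not the pool itself. PostgreSQL does not refresh updated_at automatically, so each UPDATE must set it or a trigger must be added.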

Testing requirements

  • Unit tests for all service functions
  • Integration tests for all API endpoints
  • Test data factories for consistent test setup
  • Positive and negative test cases
  • Authentication and authorization test scenarios
  • Minimum 90% code coverage
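
The 90% minimum can be enforced by Jest rather than checked by hand. A minimal jest.config.js sketch; applying the threshold to all four coverage metrics is an assumption, and the paths follow the project structure in this prompt.

```javascript
// jest.config.js (sketch)
const config = {
  testEnvironment: 'node',
  roots: ['<rootDir>/src', '<rootDir>/tests'],
  // Count every source file, including ones no test imports yet.
  collectCoverageFrom: ['src/**/*.js'],
  // Assumption: the 90% minimum applies to all four metrics.
  coverageThreshold: {
    global: { branches: 90, functions: 90, lines: 90, statements: 90 },
  },
};

module.exports = config;
```

With this in place, npx jest --coverage exits with a failure when any metric drops below the threshold.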

Additional features

  • Environment-based configuration (development, staging, production)
  • Request/response logging middleware
  • Health check endpoint (GET /api/health)
  • API versioning support (/api/v1/...)
  • Pagination for user listing endpoints
  • Basic search functionality for admin user management
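
Pagination and admin search can share one parameterized query, which fits the raw-SQL constraint. A minimal sketch using offset pagination; the function name, the page, limit, and search parameters, and the page-size bounds are assumptions.

```javascript
// Hypothetical helper: builds a { text, values } query object for pg.
function buildUserListQuery({ page, limit, search } = {}) {
  // Assumed bounds: 20 rows by default, 100 at most.
  const safeLimit = Math.min(Math.max(parseInt(limit, 10) || 20, 1), 100);
  const safePage = Math.max(parseInt(page, 10) || 1, 1);

  const values = [];
  let text = 'SELECT id, email, first_name, last_name, role, status FROM users';

  if (typeof search === 'string' && search !== '') {
    // Escape LIKE wildcards so the search term is matched literally.
    values.push(`%${search.replace(/[\\%_]/g, '\\$&')}%`);
    text += ' WHERE email ILIKE $1 OR first_name ILIKE $1 OR last_name ILIKE $1';
  }

  // The id tiebreaker keeps the order stable between pages.
  values.push(safeLimit, (safePage - 1) * safeLimit);
  text += ` ORDER BY created_at DESC, id LIMIT $${values.length - 1} OFFSET $${values.length}`;

  return { text, values };
}

module.exports = { buildUserListQuery };
```

The result can be passed directly to pool.query(buildUserListQuery(req.query)). User input only travels in values, never in the SQL text.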

Project structure

Organize code with clean architecture:

/src
  /controllers    - Request handling logic
  /services       - Business logic layer
  /models         - Data access layer
  /middleware     - Custom middleware (auth, validation, etc.)
  /routes         - API route definitions
  /utils          - Helper functions
  /config         - Configuration files
  /validators     - Input validation schemas
/tests            - Test files mirroring src structure
/docs             - API documentation
/migrations       - Database schema migrations

Expected deliverables

  1. Complete Express.js application with all endpoints implemented
  2. PostgreSQL database schema with setup scripts
  3. Comprehensive test suite with high coverage
  4. API documentation (Swagger/OpenAPI spec)
  5. README with setup instructions and API usage examples
  6. Docker configuration for easy deployment
  7. Example environment configuration files
  8. Postman collection for API testing

Performance considerations

  • Database connection pooling
  • Efficient query patterns with proper indexing
  • Response caching where appropriate
  • Request timeout handling
  • Memory usage optimization
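
Connection pooling and database-side timeouts are mostly configuration. A minimal sketch of options for a pg Pool, assuming pg is the driver and reusing the DB_* variable names from the debugging example; the function name and all numeric values are assumptions to tune per workload.

```javascript
// Hypothetical helper: the numeric values are illustrative starting points.
function buildPoolConfig(env = process.env) {
  return {
    host: env.DB_HOST,
    port: Number(env.DB_PORT ?? 5432),
    user: env.DB_USER,
    password: env.DB_PASSWORD,
    database: env.DB_NAME,
    max: 10, // upper bound on open connections in this process
    idleTimeoutMillis: 30000, // close connections idle for 30 seconds
    connectionTimeoutMillis: 2000, // fail if no connection is available in 2 seconds
    statement_timeout: 5000, // ask PostgreSQL to cancel statements after 5 seconds
  };
}

module.exports = { buildPoolConfig };
```

Create one pool at startup with new Pool(buildPoolConfig()) and share it. Since max applies per process, the total across all instances should stay below the server's max_connections.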

Development standards

  • ESLint configuration with consistent code style
  • Proper error handling throughout the application
  • Comprehensive logging for debugging
  • Clear code comments and documentation
  • Git-ready project with proper .gitignore

Please implement this as a production-ready API that follows Node.js and REST API best practices, with emphasis on security, maintainability, and comprehensive testing.