Chapter 05

Avoiding common challenges to adoption

Like any technology, agentic coding tools can't be deployed successfully in a vacuum. Here's how to sidestep the most common adoption challenges and ensure your Claude Code rollout drives impact, fast:

Don't fall into the "do everything" trap

Agentic tools are enthusiastic, but they don't always have enough context to be effective. New users often hand them massive, unbounded tasks and get poor results. The solution? Test-driven development (TDD), which gives your agentic coding tool guardrails and clear success criteria.

Start with test specifications: Instead of asking Claude Code to "build a user authentication system," have it write comprehensive tests first. Ask for test cases that define exactly what success looks like: authentication flows, edge cases, error handling, and security requirements.

Implement features incrementally: Break down your request into small, testable chunks. Have Claude Code implement just enough code to make one test pass at a time. For example, start with basic login validation, then add password hashing, then session management.

Validate at each checkpoint: After each implementation step, run the tests and review the code changes. Claude Code can help you analyze test results and identify issues, but don't let it move forward until the current functionality is solid.

Expand scope gradually: Once core functionality is working and tested, add new requirements one at a time. Ask Claude Code to write tests for each new feature first, then implement it. This prevents scope creep and maintains code quality.

Work iteratively with Claude Code: Take advantage of the command-line workflow by issuing focused requests, such as "write tests for user registration" followed by "implement the registration logic to pass these tests," rather than one massive "build everything" request.
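
Here's a minimal sketch of what that loop might produce after the first two increments (login validation, then password hashing). The function names, the 8-character minimum, the in-memory user store, and the PBKDF2 settings are all assumptions for illustration, not a production-ready design.

```python
import hashlib
import hmac
import os
import unittest

MIN_PASSWORD_LENGTH = 8  # Assumption: illustrative policy, not a recommendation
ITERATIONS = 100_000     # Assumption: illustrative PBKDF2 work factor


class LoginSpec(unittest.TestCase):
    """Written first: these tests define what success looks like."""

    def setUp(self):
        self.users = {}
        register(self.users, "ada", "correct horse")

    def test_rejects_short_password(self):
        with self.assertRaises(ValueError):
            register(self.users, "bob", "short")

    def test_accepts_correct_password(self):
        self.assertTrue(login(self.users, "ada", "correct horse"))

    def test_rejects_wrong_password_or_unknown_user(self):
        self.assertFalse(login(self.users, "ada", "wrong password"))
        self.assertFalse(login(self.users, "eve", "correct horse"))

    def test_does_not_store_plaintext(self):
        _salt, digest = self.users["ada"]
        self.assertNotEqual(digest, b"correct horse")


# Hypothetical implementation: just enough code to pass the tests above.
def hash_password(password: str, salt: bytes) -> bytes:
    return hashlib.pbkdf2_hmac("sha256", password.encode(), salt, ITERATIONS)


def register(users: dict, name: str, password: str) -> None:
    if len(password) < MIN_PASSWORD_LENGTH:
        raise ValueError("password too short")
    salt = os.urandom(16)  # A fresh random salt for each user
    users[name] = (salt, hash_password(password, salt))


def login(users: dict, name: str, password: str) -> bool:
    if name not in users:
        return False
    salt, digest = users[name]
    # compare_digest avoids leaking information through comparison timing
    return hmac.compare_digest(digest, hash_password(password, salt))


def run_checkpoint() -> bool:
    """Run the spec; only move to the next feature when this returns True."""
    suite = unittest.defaultTestLoader.loadTestsFromTestCase(LoginSpec)
    return unittest.TextTestRunner(verbosity=0).run(suite).wasSuccessful()


if __name__ == "__main__":
    print("Ready for the next step:", run_checkpoint())
```

Session management is deliberately absent. It would arrive as a new set of failing tests once this checkpoint passes.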

Check out the appendix for an example of how to run test-driven development with Claude Code.

Overcome the context gap

"This isn't working" or "The button is too big" gives your AI nothing to work with. Vague descriptions like these lead to wasted iterations and frustrating debugging sessions. Instead, err on the side of oversharing context with Claude, and give it clear, actionable feedback.

Share comprehensive error information: Instead of "it crashed," provide the full error message, stack trace, and the specific action that triggered it. Copy-paste terminal output, browser console errors, or IDE error panels directly into your Claude Code session.

Document the complete environment: Include your operating system, language versions, framework details, and relevant dependencies. Claude Code needs to understand your technical stack to provide accurate solutions.

Use visual debugging strategically: For UI issues, take screenshots and describe exactly what's wrong: "the login button extends 20px beyond the container border on mobile screens" rather than "the button looks weird." For command-line tools, share the terminal output from before and after the change.

Spell out expected vs. actual behavior: Write clear acceptance criteria like "Expected: API returns 200 status with user data. Actual: Returns 401 with 'invalid token' message." This gives Claude Code a concrete target to work toward.

Include relevant file contents: Share the specific code files, configuration files, or data that relate to your issue. Claude Code can't debug code it can't see.
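
One way to make these habits routine is to gather the context into a single report you can paste into your session. This is a rough sketch: the build_bug_report helper, its layout, the failing fetch_user call, and the file name are hypothetical, not part of Claude Code.

```python
import platform
import traceback


def build_bug_report(action: str, expected: str, actual: str,
                     error: BaseException, files: dict) -> str:
    """Hypothetical helper: bundle debugging context into one block of text."""
    trace = "".join(
        traceback.format_exception(type(error), error, error.__traceback__)
    )
    sections = [
        f"Action: {action}",
        f"Expected: {expected}",
        f"Actual: {actual}",
        f"Environment: {platform.system()} {platform.release()}, "
        f"Python {platform.python_version()}",
        f"Stack trace:\n{trace}",
    ]
    # Append each relevant file so the code in question is visible
    for path, contents in files.items():
        sections.append(f"File {path}:\n{contents}")
    return "\n\n".join(sections)


def fetch_user(token: str) -> dict:
    # Hypothetical failing call that stands in for your real bug
    raise PermissionError("401: invalid token")


try:
    fetch_user("sample-token")
except PermissionError as exc:
    report = build_bug_report(
        action="Requested the user profile after logging in",
        expected="API returns 200 status with user data",
        actual="Returns 401 with 'invalid token' message",
        error=exc,
        files={"config.py": "TOKEN_TTL_SECONDS = 60"},  # Hypothetical file
    )
    print(report)
```

Add framework and dependency versions to the environment line as needed, and remove secrets such as API keys before sharing the report.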

Check out the appendix for a sample prompt that offers ample context for Claude to (hopefully) zero in on the root cause of a software bug.

Prioritize prompt engineering

Success with agentic coding requires learning to communicate effectively with AI. Many developers jump in expecting Claude Code to read their minds, then get frustrated with subpar results. As with any AI agent, the structure, content, and order of your prompt largely determine the quality of what you get back.
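
As a simple illustration of structure, content, and order, the sketch below assembles a prompt from fixed sections and refuses to continue if one is empty. The section names, their order, and the sample project details are assumptions, not a format Claude Code requires.

```python
# Assumption: one plausible ordering, from background to definition of done
SECTION_ORDER = ["Context", "Task", "Constraints", "Acceptance criteria"]


def build_prompt(sections: dict) -> str:
    """Hypothetical helper: join sections in a fixed order, rejecting gaps."""
    missing = [name for name in SECTION_ORDER if not sections.get(name, "").strip()]
    if missing:
        raise ValueError("prompt is missing: " + ", ".join(missing))
    return "\n\n".join(
        f"{name}:\n{sections[name].strip()}" for name in SECTION_ORDER
    )


# Hypothetical project details, supplied in any order
prompt = build_prompt({
    "Task": "Optimize the database query behind the order history page.",
    "Context": "The page currently takes 2 seconds to respond.",
    "Acceptance criteria": "Response time under 500ms; all existing tests pass.",
    "Constraints": "Keep the response format unchanged.",
})
print(prompt)
```

The check for empty sections is the useful part: a blank "Acceptance criteria" entry is a sign that you haven't yet decided what success looks like.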

Mastering Claude Code communication

Treat Claude like an engineer: Ask yourself whether a teammate would understand exactly what you want from the prompt alone. If not, anticipate the questions they'd ask and the details they'd need before starting work, and give Claude those answers up front.

Use technical precision: Replace vague terms with specific technical language. Instead of "make it faster," specify "optimize the database query to reduce response time from 2 seconds to under 500ms" or "implement caching to reduce API calls."

Provide examples and constraints: Show Claude Code what success looks like with concrete examples. "Follow this existing API pattern [paste code]" or "Use this coding style [share style guide]" gives clearer direction than abstract requirements.

Break complex tasks into focused commands: Rather than "build a complete e-commerce system," use sequential prompts: "Create the database schema," then "implement product catalog API," then "add shopping cart functionality." Each command should have a single, clear objective.

Learn incremental refinement: Start with basic functionality and improve it iteratively. "Create a simple user login form," followed by "add input validation," then "implement password strength requirements," produces better results than trying to specify everything upfront.

Master the feedback loop: Give Claude Code specific feedback on its output. "The error handling is too generic. Add specific validation for email format and password length" leads to better improvements than "fix the validation."

Practice context management: Understand what information Claude Code retains within a session and what you need to restate. Reference previous work explicitly: "Using the authentication middleware from earlier, now add role-based permissions."
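
Several of these tips fit together as one loop: send a single objective, name the work it builds on, and stop when a step needs feedback. In this sketch, run_steps, send, and passes are hypothetical stand-ins for typing a prompt and reviewing the result; none of them is a Claude Code API.

```python
from typing import Callable, List


def run_steps(steps: List[str],
              send: Callable[[str], None],
              passes: Callable[[str], bool]) -> List[str]:
    """Hypothetical loop: one objective per prompt, gated by a review."""
    completed: List[str] = []
    for step in steps:
        prompt = step
        if completed:
            # Reference earlier work explicitly instead of assuming it is implied
            prompt = f"Building on earlier work ({'; '.join(completed)}): {step}"
        send(prompt)
        if not passes(step):
            break  # Stop here and give specific feedback before continuing
        completed.append(step)
    return completed


steps = [
    "create the database schema",
    "implement product catalog API",
    "add shopping cart functionality",
]
sent: List[str] = []
# Assumption: prompts are only recorded, and the cart step fails its review
done = run_steps(steps, send=sent.append, passes=lambda step: "cart" not in step)
print(done)  # ['create the database schema', 'implement product catalog API']
```

Because the loop stops at the first failed review, your feedback targets one small change rather than the whole system.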

Check out the appendix for a sample prompt structured to produce effective output.