Chapter 07

Beyond the obvious: innovative agentic coding applications

The most exciting agentic coding use cases often come from unexpected places. Organizations like Brex and Rakuten are discovering that Claude Code's capabilities extend far beyond basic code generation and can transform business processes.

Teams are building specialized agents on top of agentic coding platforms like the Claude Code SDK, creating domain-specific AI assistants that understand each team's technical challenges and business requirements. Here are a few examples:

Intelligent on-call automation: Deploy agents that monitor system health, parse complex log files, correlate errors across microservices, and implement targeted fixes. These agents can handle routine incidents like memory leaks, database connection issues, or services that need to scale, escalating only when human judgment is required.

Migration and modernization specialists: Create purpose-built agents for specific technology transitions. A legacy-to-cloud agent might learn the patterns in your existing mainframe COBOL and systematically convert that code to containerized microservices, preserving business logic while updating the architecture.

Continuous documentation engines: Develop agents that monitor code changes, understand architectural decisions, and automatically update technical documentation. These agents can keep API documentation, system diagrams, and runbooks in sync with the actual implementation.

Performance optimization agents: Build specialized agents that analyze application performance, identify bottlenecks, and implement optimizations. They can monitor database query performance, suggest indexing strategies, or optimize algorithm implementations based on production metrics.

Regulatory compliance agents: Create agents that understand specific regulatory requirements (GDPR, SOX, HIPAA) and continuously audit codebases for compliance issues, automatically implementing required controls and documentation.
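
To make the on-call example concrete, here is a minimal sketch of the triage step such an agent might rely on: group errors from different services by trace ID, apply a known fix when the first error matches a routine pattern, and escalate everything else. It uses plain Python rather than the Claude Code SDK, and the log format, service names, error signatures, and action names are all hypothetical.

```python
import re
from collections import defaultdict

# Assumed log format: "<service> <level> trace=<id> <message>", in time order.
LOG_LINE = re.compile(
    r"^(?P<service>\S+) (?P<level>\S+) trace=(?P<trace>\S+) (?P<message>.*)$"
)

# Hypothetical runbook mapping error signatures to pre-approved actions.
ROUTINE_FIXES = {
    "out of memory": "restart_service",
    "connection pool exhausted": "recycle_db_connections",
    "queue depth exceeded": "scale_out",
}


def correlate_errors(lines):
    """Group ERROR lines by trace ID, keeping their original order."""
    incidents = defaultdict(list)
    for line in lines:
        match = LOG_LINE.match(line)
        if match and match["level"] == "ERROR":
            incidents[match["trace"]].append((match["service"], match["message"]))
    return dict(incidents)


def triage(errors):
    """Return (action, service) for one incident."""
    # Simplifying assumption: the earliest error in a trace is its origin.
    service, message = errors[0]
    for signature, action in ROUTINE_FIXES.items():
        if signature in message.lower():
            return action, service
    # No known signature matched, so hand the incident to a person.
    return "escalate_to_human", service


# Hypothetical log lines for illustration.
logs = [
    "orders-db ERROR trace=a1 Connection pool exhausted",
    "checkout ERROR trace=a1 upstream timeout",
    "checkout INFO trace=b2 request ok",
    "billing ERROR trace=c3 ledger totals do not match",
]

for trace, errors in correlate_errors(logs).items():
    print(trace, triage(errors))
# a1 ('recycle_db_connections', 'orders-db')
# c3 ('escalate_to_human', 'billing')
```

Making escalation the default, with automated fixes limited to an explicit allowlist, is one way to keep unfamiliar failures in human hands.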
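
A documentation engine first needs to know where docs and code disagree. The sketch below shows one possible drift check, assuming a Python codebase and a hypothetical doc convention of one "API: name(params)" line per function. The helper names and sample functions are invented for illustration.

```python
import ast
import re

# Hypothetical doc convention: one "API: name(param, param)" line per function.
DOC_ENTRY = re.compile(r"^API: (\w+)\((.*)\)$", re.MULTILINE)


def public_functions(source):
    """Map each top-level public function to its regular parameter names."""
    # Positional-only, keyword-only, *args and **kwargs are ignored for brevity.
    return {
        node.name: [arg.arg for arg in node.args.args]
        for node in ast.parse(source).body
        if isinstance(node, (ast.FunctionDef, ast.AsyncFunctionDef))
        and not node.name.startswith("_")
    }


def documented_functions(doc):
    """Map each documented function to the parameter names the docs list."""
    return {
        name: [p.strip() for p in params.split(",") if p.strip()]
        for name, params in DOC_ENTRY.findall(doc)
    }


def find_drift(source, doc):
    """Report functions that are missing from, stale in, or changed versus the docs."""
    actual = public_functions(source)
    documented = documented_functions(doc)
    shared = actual.keys() & documented.keys()
    return {
        "undocumented": sorted(actual.keys() - documented.keys()),
        "removed": sorted(documented.keys() - actual.keys()),
        "changed": sorted(n for n in shared if actual[n] != documented[n]),
    }


# Hypothetical module and docs that have drifted apart.
source = (
    "def create_user(name, email):\n    pass\n\n"
    "def delete_user(user_id):\n    pass\n"
)
doc = "API: create_user(name)\nAPI: list_users()\n"

print(find_drift(source, doc))
# {'undocumented': ['delete_user'], 'removed': ['list_users'], 'changed': ['create_user']}
```

A report like this could run on every commit and give the agent a short list of entries to rewrite instead of regenerating all documentation each time.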
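
A compliance agent might run many small audit rules across a codebase. As a rough sketch of one such rule, the code below flags logging calls that appear to include personal data. The list of sensitive field names is a hypothetical placeholder, not a definition taken from GDPR, SOX, or HIPAA, and name matching alone would not establish compliance.

```python
import ast

# Hypothetical field names treated as personal data; a real list would come
# from your own data classification policy.
SENSITIVE_FIELDS = {"email", "ssn", "diagnosis"}

# Method names used by Python's standard logging loggers.
LOG_METHODS = {"debug", "info", "warning", "error", "exception", "critical"}


def referenced_name(node):
    """Return the variable or attribute name a node refers to, if any."""
    if isinstance(node, ast.Attribute):
        return node.attr
    if isinstance(node, ast.Name):
        return node.id
    return None


def audit_logging(source):
    """Return sorted (line, field) pairs where a log call references a sensitive name."""
    findings = set()
    for node in ast.walk(ast.parse(source)):
        # Assumption: any call like obj.info(...) or obj.error(...) is a log call.
        is_log_call = (
            isinstance(node, ast.Call)
            and isinstance(node.func, ast.Attribute)
            and node.func.attr in LOG_METHODS
        )
        if not is_log_call:
            continue
        arguments = [*node.args, *(kw.value for kw in node.keywords)]
        for argument in arguments:
            # Walking each argument also reaches expressions inside f-strings.
            for child in ast.walk(argument):
                name = referenced_name(child)
                if name in SENSITIVE_FIELDS:
                    findings.add((node.lineno, name))
    return sorted(findings)


# Hypothetical code under audit.
sample = (
    'logger.info("login %s", user.id)\n'
    'logger.info(f"reset sent to {user.email}")\n'
)

print(audit_logging(sample))
# [(2, 'email')]
```

Findings with line numbers give the agent a precise place to propose a fix, such as masking the field, and give reviewers a record of what was checked.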

What types of agents would you build?

Looking forward

Agentic coding represents a fundamental shift in how we build software, from human-written to human-guided development. The organizations seeing the most success aren't the ones that move fastest, but the ones that build the strongest foundations.

Start small with a pilot group. Build your internal expertise. Create the infrastructure for success. Then scale deliberately, using hackathons and internal champions to drive adoption.

Agentic coding is a cognitive multiplier for your team. The only question is how quickly you can help them harness it.

Ready to scale agentic coding across your organization? Reach out to our team to learn more.

Note: As agentic coding evolves rapidly, best practices continue to emerge. This guide reflects current insights as of August 2025.