Chapter 01

Foreword

How to transform your engineering organization with Claude Code, from pilot to production

Over the last year, agentic coding tools like Claude Code have become table stakes for engineers, serving as a force multiplier for organizations of all sizes. In this new landscape, technical leaders face a critical question: How do you scale agentic coding tools from a handful of early adopters to an entire engineering organization?

The stakes have never been higher. Companies that successfully deploy agentic coding at scale are transforming how their teams work, shortening development cycles and freeing engineers to focus on architecture and innovation rather than repetitive implementation tasks. Meanwhile, organizations that approach this transformation haphazardly often face resistance to adoption, inconsistent results, and missed opportunities to fundamentally reimagine how software gets built.

The good news is that successful patterns have emerged. Working with engineering teams across industries and company sizes, we've identified the critical factors that separate thriving agentic engineering cultures from those that struggle. Choosing the right tool is only part of it: success also depends on thoughtfully orchestrating changes to workflows, team dynamics, skill development, and even how you measure engineering success.

Based on insights from Anthropic's Applied AI team and lessons learned from our customers, this guide shares best practices for rolling out agentic coding tools across your organization.

Let's dive in.