Chapter 04

Measuring ROI

Pilots matter only if they drive value and highlight the art of the possible. For most engineering leaders, "How do we measure ROI?" remains the top question to answer before they can drive wider adoption.

Beyond simply counting lines of code (a notoriously unreliable metric), teams are finding both quantitative and qualitative ways to assess agentic coding's impact:

Sprint throughput: Teams with mature DevOps practices correlate agentic coding adoption with feature delivery speed

Time-to-completion: Track how long standard tasks take before and after adoption

Migration acceleration: Reduced time to migrate from legacy codebases to modern systems

Developer satisfaction surveys: Self-reported reductions in time spent on repetitive tasks and increases in time spent on thoughtful design work

Onboarding speed: Increased time to productivity for new hires

Cross-team collaboration: Less reliance on developers to prototype and test products before deployment
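
Time-to-completion is often the easiest of these metrics to start with. Here is a minimal sketch of a before-and-after comparison, assuming you can export task durations from your issue tracker and group them by task type. The function name, task types, and hours are hypothetical placeholders, not real results.

```python
from statistics import median

# Hypothetical placeholder data: hours to complete comparable tasks, by task type.
hours_before = {"bug_fix": [6, 8, 10], "new_endpoint": [16, 20, 30]}
hours_after = {"bug_fix": [4, 5, 9], "new_endpoint": [10, 12, 14]}


def median_time_reduction(before, after):
    """Hypothetical helper: fractional drop in median duration per task type."""
    reductions = {}
    # Compare only task types that appear in both periods.
    for task_type in sorted(before.keys() & after.keys()):
        baseline = median(before[task_type])
        reductions[task_type] = (baseline - median(after[task_type])) / baseline
    return reductions


for task_type, drop in median_time_reduction(hours_before, hours_after).items():
    print(f"{task_type}: {drop:.1%} less time")
# bug_fix: 37.5% less time
# new_endpoint: 40.0% less time
```

Medians keep one unusually long task from skewing the result, and grouping by task type avoids crediting the tool for a shift toward easier work. A before-and-after comparison still shows correlation rather than causation, so note any other process changes made in the same period.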

Claude Code also includes built-in productivity tracking through Activity Metrics. Insights include:

Lines of code accepted: Track the volume of Claude Code output that developers actually accept and use

Suggestion accept rate: Understand how well Claude Code's suggestions align with your team's needs

Activity trends: Monitor daily active users and sessions to see adoption patterns

Spend tracking: View organization-wide and per-user spending with daily granularity

Team insights: See individual developer metrics, including average daily spend and lines per day
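
To show how figures like these can relate to one another, here is a rough sketch that rolls per-user daily records up into similar summaries. The record fields, function names, formulas, and values are all assumptions for illustration; they are not Claude Code's actual data format, and its own metric definitions may differ.

```python
from collections import defaultdict
from dataclasses import dataclass


@dataclass
class DailyUsage:
    """Hypothetical record: one row per user per active day."""
    user: str
    day: str
    lines_accepted: int
    suggestions_offered: int
    suggestions_accepted: int
    spend_usd: float


def org_summary(records):
    """Assumed definitions of organization-wide totals and trends."""
    users_by_day = defaultdict(set)
    for r in records:
        users_by_day[r.day].add(r.user)
    offered = sum(r.suggestions_offered for r in records)
    accepted = sum(r.suggestions_accepted for r in records)
    return {
        "lines_accepted": sum(r.lines_accepted for r in records),
        # Pool the counts so light and heavy users are weighted by volume.
        "accept_rate": accepted / offered if offered else 0.0,
        "daily_active_users": {d: len(u) for d, u in sorted(users_by_day.items())},
        "spend_usd": sum(r.spend_usd for r in records),
    }


def per_user_summary(records):
    """Assumed definition: averages are taken over each user's active days."""
    by_user = defaultdict(list)
    for r in records:
        by_user[r.user].append(r)
    return {
        user: {
            "avg_daily_spend": sum(r.spend_usd for r in rows) / len(rows),
            "lines_per_day": sum(r.lines_accepted for r in rows) / len(rows),
        }
        for user, rows in by_user.items()
    }


# Made-up placeholder values, not real usage data.
usage = [
    DailyUsage("dev_a", "day_1", 120, 20, 15, 4.0),
    DailyUsage("dev_b", "day_1", 40, 10, 5, 2.0),
    DailyUsage("dev_a", "day_2", 80, 10, 8, 3.0),
]

print(org_summary(usage))
print(per_user_summary(usage))
```

Usage figures like these describe adoption and cost, so they tend to be most persuasive when paired with an outcome measure such as sprint throughput or time-to-completion.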

Ultimately, the most compelling metric might be the simplest: "This task used to take our team a week. Now one engineer completes it in half a day."
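
A statement like that can be turned into a back-of-the-envelope ROI estimate. The sketch below assumes a three-person team working full time for a five-day week; the team size, cost per person-day, tool spend, and function name are hypothetical and should be replaced with your own numbers.

```python
def estimate_roi(days_before, days_after, cost_per_day, tool_spend):
    """Hypothetical helper: ROI as (value of time saved - spend) / spend."""
    value_saved = (days_before - days_after) * cost_per_day
    return (value_saved - tool_spend) / tool_spend


# Assumed inputs: 3 people x 5 days before, 1 person x half a day after.
person_days_before = 3 * 5
person_days_after = 1 * 0.5

# Placeholder costs in dollars, not real figures.
roi = estimate_roi(person_days_before, person_days_after,
                   cost_per_day=800, tool_spend=200)

print(f"Person-days saved: {person_days_before - person_days_after}")
print(f"Net return per dollar spent: {roi:.1f}")
# Person-days saved: 14.5
# Net return per dollar spent: 57.0
```

A single standout task is likely to overstate the typical return, so an estimate like this is more credible when repeated across a representative mix of work and adjusted for time spent on review and rework.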