Chapter 03

Rolling out agentic coding at your organization

The most successful agentic coding rollouts follow a deliberate expansion strategy that builds expertise and enthusiasm organically. Here's what we've seen work:

Start with power users

Begin with a pilot group of 20-50 developers who are already comfortable with AI-assisted tools. They aren't just your early adopters; they're your future agentic coding champions. Task them with:

  • Using Claude Code for common use cases. Hands-on time is the best way to discover which customizations are useful and to confirm the tool works well with your codebase.
  • Creating custom slash commands in Claude Code tailored to your organization's codebase and standards, such as /migrate-db for database schema updates, /add-feature with company-specific boilerplate, and /fix-security for common vulnerability patches.
  • Documenting coding standards, gotchas, and best practices in CLAUDE.md files, special files that Claude automatically pulls into context when starting a new conversation. (Remember: take time to iterate on your CLAUDE.md files as you would any other agentic prompt. The devil is in the details!)
  • Identifying repetitive coding workflows that Claude Code can automate. Talking with development teams, DevOps engineers, and technical leads across the organization surfaces the pain points that consume significant developer time, such as boilerplate code generation, test suite creation, documentation updates, code refactoring, API client generation, dependency updates, and routine bug fixes.
  • Establishing a dedicated Slack or Teams channel for sharing best practices, troubleshooting issues, and broader discussion.
  • Building wrapper scripts to handle authentication for third-party tools, like AWS and GCP.
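
To make the custom slash commands concrete, here's a minimal sketch that seeds the three examples into a repository. It assumes Claude Code reads project commands from Markdown files in .claude/commands/, uses the file name as the command name, and replaces $ARGUMENTS with whatever follows the command; check the current docs for your version. The prompt text and the install_commands helper are hypothetical.

```python
import sys
from pathlib import Path

# Hypothetical prompt bodies; replace them with your organization's standards.
# Assumption: $ARGUMENTS is replaced with the text typed after the command.
COMMANDS = {
    "migrate-db": (
        "Write a database schema migration for: $ARGUMENTS\n"
        "Follow the migration conventions in CLAUDE.md and include a rollback.\n"
    ),
    "add-feature": (
        "Scaffold the following feature using our boilerplate: $ARGUMENTS\n"
        "Add tests that match the existing test layout.\n"
    ),
    "fix-security": (
        "Find and patch this vulnerability: $ARGUMENTS\n"
        "Explain the root cause and add a regression test.\n"
    ),
}


def install_commands(repo_root):
    """Hypothetical helper: write missing command files, return the new paths."""
    # Assumption: project-level commands live in .claude/commands/.
    commands_dir = Path(repo_root) / ".claude" / "commands"
    commands_dir.mkdir(parents=True, exist_ok=True)

    created = []
    for name, prompt in COMMANDS.items():
        path = commands_dir / f"{name}.md"
        if path.exists():
            continue  # Keep any version the team has already customized.
        path.write_text(prompt, encoding="utf-8")
        created.append(path)
    return created


if __name__ == "__main__" and len(sys.argv) > 1:
    for new_path in install_commands(sys.argv[1]):
        print(f"Created {new_path}")
```

Pass the repository root as the only argument, then commit the generated files so the whole team gets the same commands. Existing files are skipped, so rerunning the script won't overwrite a team's edits.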

For more tips, check out our Eng Blog article on Claude Code best practices.
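
As for the authentication wrappers on the pilot group's task list, one possible shape for AWS is sketched here: check for valid credentials, log in only if needed, then run the requested command under that profile. It assumes AWS CLI v2 with a profile configured for SSO. The dev-readonly profile name and both helper functions are hypothetical.

```python
import os
import subprocess
import sys

DEFAULT_PROFILE = "dev-readonly"  # Hypothetical SSO profile name.

# Static credentials in the environment take precedence over AWS_PROFILE.
STATIC_CREDENTIAL_VARS = {
    "AWS_ACCESS_KEY_ID",
    "AWS_SECRET_ACCESS_KEY",
    "AWS_SESSION_TOKEN",
}


def ensure_aws_login(profile, run=subprocess.run):
    """Hypothetical helper: trigger an SSO login only if credentials fail."""
    identity_check = ["aws", "sts", "get-caller-identity", "--profile", profile]
    if run(identity_check, capture_output=True).returncode == 0:
        return
    # Assumption: the profile uses SSO. Raises if the login fails.
    run(["aws", "sso", "login", "--profile", profile], check=True)


def run_with_aws(command, profile=DEFAULT_PROFILE, run=subprocess.run):
    """Hypothetical helper: run command under profile, return its exit code."""
    ensure_aws_login(profile, run)
    env = {k: v for k, v in os.environ.items() if k not in STATIC_CREDENTIAL_VARS}
    env["AWS_PROFILE"] = profile
    return run(command, env=env).returncode


if __name__ == "__main__" and len(sys.argv) > 1:
    sys.exit(run_with_aws(sys.argv[1:]))
```

Saved under a hypothetical name like with_aws.py, it could be invoked as python with_aws.py aws s3 ls. Mentioning the wrapper in CLAUDE.md lets Claude call it without handling credentials directly.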

Launch with a hackathon

Rather than running a phased rollout that leaves teams waiting their turn, unite your organization with a kick-off hackathon. Your pilot users become mentors, sharing prompts and techniques while everyone learns together. This creates network effects that accelerate both adoption and organic learning. Bonus points if you order pizzas to stave off hunger and drive participation.

Scale through internal expertise

As adoption grows, your pilot users evolve into internal consultants. Eventually, your organization will be able to run its own agentic coding workshops, with early adopters leading sessions and creating ongoing educational content based on what they've learned.

Sharing CLAUDE.md files

CLAUDE.md files are an ideal place to document repository etiquette, developer environment setup, and any unexpected behaviors particular to a given project. Their real power emerges when they're shared strategically across teams and organizations, creating a knowledge layer that scales AI-powered development. Here are some best practices for using them at scale:

Create project-level CLAUDE.md files: Name the file CLAUDE.md and check it into git so that you can share it across sessions and with your team. This simple practice means individual Claude Code sessions all start from the same team-agreed context.

Commit to the main branch: Place CLAUDE.md in your repository root and commit it to your main branch. Every developer who clones the repository then automatically inherits the project's Claude Code configuration and context.

Include in onboarding checklists: Make reviewing and understanding the project's CLAUDE.md file part of your developer onboarding process. New team members should understand not just the codebase, but how Claude Code should be used within the project context.

Version control like documentation: Treat CLAUDE.md changes with the same rigor as documentation updates. Include updates in pull requests when architectural decisions change, new development patterns emerge, or team conventions evolve.

Branch-specific variations: For projects with significantly different development patterns across branches (feature branches, release branches), consider branch-specific CLAUDE.md content that reflects the current development focus.
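
The advice to version CLAUDE.md like documentation can be backed by a lightweight pull request check. This minimal sketch lists changes to convention-related paths that arrive without a matching CLAUDE.md update. It assumes CLAUDE.md sits in the repository root and that the base branch has been fetched; the watched paths and helper names are hypothetical.

```python
import subprocess
import sys

# Hypothetical paths whose changes often signal new architecture or conventions.
WATCHED_PREFIXES = ("docs/architecture/", "migrations/", ".github/workflows/")


def changed_files(base):
    """Hypothetical helper: files changed on HEAD since it diverged from base."""
    result = subprocess.run(
        ["git", "diff", "--name-only", f"{base}...HEAD"],
        capture_output=True,
        text=True,
        check=True,
    )
    return result.stdout.splitlines()


def unreviewed_changes(files):
    """Hypothetical helper: watched files changed without a CLAUDE.md update."""
    # Assumption: the project's CLAUDE.md lives in the repository root.
    if "CLAUDE.md" in files:
        return []
    return [path for path in files if path.startswith(WATCHED_PREFIXES)]


if __name__ == "__main__" and len(sys.argv) > 1:
    flagged = unreviewed_changes(changed_files(sys.argv[1]))
    if flagged:
        print("Does CLAUDE.md need an update? These files changed:")
        for path in flagged:
            print(f"  {path}")
```

Pass the pull request's base (for example, origin/main) as the argument. The script prints a reminder rather than failing the build, since not every change to these paths alters team conventions.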

See the appendix for an example project-level CLAUDE.md structure.