Chapter 06

Security first: protecting your codebase

Security considerations aren't optional. They're foundational to adopting agentic coding successfully. Unlike traditional development, where security reviews often happen at the end, agentic tools require security-by-design thinking from day one.

While Claude Code can help you write more secure code, we recommend using it alongside your team's existing security tools rather than as a replacement for them.

Policy-as-code enforcement: Create explicit security policies in your CLAUDE.md files that Claude Code can reference. For example: "All database queries must use parameterized statements," "API endpoints require authentication middleware," or "No hardcoded secrets in configuration files."
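
One way to keep written policies and automated checks in step is to define the policies once, render them into CLAUDE.md, and back them with deterministic tests where you can. The sketch below does this for the three example policies. The policy IDs, the section heading, both function names, and the secret-matching pattern are assumptions for illustration, and the pattern is far simpler than a dedicated secret scanner.

```python
import re

# The three example policies; the IDs are hypothetical labels.
POLICIES = {
    "SEC-1": "All database queries must use parameterized statements.",
    "SEC-2": "API endpoints require authentication middleware.",
    "SEC-3": "No hardcoded secrets in configuration files.",
}

# Assumption: config lines look like "key: value" or "key=value".
SECRET_LINE = re.compile(
    r"^\s*[\w.-]*(password|secret|token|api_key)[\w.-]*\s*[:=]\s*(?P<value>\S+)",
    re.IGNORECASE,
)


def render_claude_md_section(policies: dict[str, str]) -> str:
    """Format the policies as a markdown section to paste into CLAUDE.md."""
    lines = ["## Security policies", ""]
    lines += [f"- {pid}: {text}" for pid, text in policies.items()]
    return "\n".join(lines) + "\n"


def find_hardcoded_secrets(config_text: str) -> list[int]:
    """Return line numbers that assign a literal value to a secret-like key (SEC-3)."""
    hits = []
    for number, line in enumerate(config_text.splitlines(), start=1):
        match = SECRET_LINE.match(line)
        # Values like ${API_KEY} are environment references, not literals.
        if match and not match.group("value").strip("'\"").startswith("${"):
            hits.append(number)
    return hits


sample = "db_host: localhost\ndb_password: hunter2\napi_key: ${API_KEY}\n"
print(find_hardcoded_secrets(sample))  # [2]
```

The CLAUDE.md section guides what Claude Code writes, while the check can run in CI and catch violations no matter who wrote the code.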

Security review automation: Use the /security-review command to run ad hoc security analyses from your terminal before committing code. The command uses a specialized security-focused prompt that checks for common vulnerability patterns, including SQL injection risks, cross-site scripting (XSS), authentication and authorization flaws, insecure data handling, and dependency vulnerabilities. You can also configure a custom /security-review slash command that audits GitHub Actions workflows against the policies defined in your CLAUDE.md files.
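
A workflow-auditing command might be installed with a short script like this one. It assumes project slash commands are markdown files under .claude/commands/ whose filename becomes the command name; confirm this against the current Claude Code documentation. The prompt wording and the install_command helper are hypothetical.

```python
from pathlib import Path

# Hypothetical prompt text; adapt the checks to your own policies.
PROMPT = """\
Audit every workflow in .github/workflows/ against the security policies in CLAUDE.md.
Pay particular attention to:
- third-party actions that are not pinned to a full commit SHA
- GITHUB_TOKEN permissions broader than the job needs
- untrusted event data interpolated directly into run steps
For each finding, report the file, the violated policy, and a proposed fix.
"""


def install_command(repo_root: Path, name: str = "security-review") -> Path:
    """Write the prompt to the assumed project command directory and return its path."""
    commands_dir = repo_root / ".claude" / "commands"  # assumed location
    commands_dir.mkdir(parents=True, exist_ok=True)
    path = commands_dir / f"{name}.md"
    path.write_text(PROMPT, encoding="utf-8")
    return path
```

Committing the generated file gives everyone on the project the same audit prompt. If you want to keep the general-purpose review separate, pass a different name.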

Security pattern libraries: Build a repository of approved security patterns that Claude Code can reference. Instead of letting it improvise authentication logic, provide tested, compliant examples it should follow.
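
An entry in such a library could be as small as the sketch below: salted password hashing with PBKDF2 from the Python standard library. The algorithm choice, iteration count, storage format, and function names are assumptions; your security team should set the approved values.

```python
import hashlib
import hmac
import secrets

ITERATIONS = 600_000  # assumed work factor; set this from your own policy


def hash_password(password: str) -> str:
    """Hash a password with a fresh random salt and encode the parameters with it."""
    salt = secrets.token_bytes(16)
    digest = hashlib.pbkdf2_hmac("sha256", password.encode("utf-8"), salt, ITERATIONS)
    # Hypothetical storage format: scheme$iterations$salt$digest
    return f"pbkdf2_sha256${ITERATIONS}${salt.hex()}${digest.hex()}"


def verify_password(password: str, stored: str) -> bool:
    """Recompute the hash using the stored salt and iteration count."""
    _scheme, iterations, salt_hex, digest_hex = stored.split("$")
    candidate = hashlib.pbkdf2_hmac(
        "sha256", password.encode("utf-8"), bytes.fromhex(salt_hex), int(iterations)
    )
    # Constant-time comparison avoids leaking how many bytes matched.
    return hmac.compare_digest(candidate, bytes.fromhex(digest_hex))
```

Storing the iteration count with each hash lets you raise the work factor later without invalidating existing passwords.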

Automated vulnerability remediation: Use Claude Code not only to identify security issues but also to propose specific fixes. "This SQL query is vulnerable to injection; here's the parameterized version" becomes part of its standard response pattern.
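
For the SQL injection case, the before and after might look like this minimal sketch, which uses an in-memory SQLite database. The users table, its rows, and both function names are hypothetical.

```python
import sqlite3

# Hypothetical schema and data for the demonstration.
conn = sqlite3.connect(":memory:")
conn.execute("CREATE TABLE users (name TEXT)")
conn.executemany("INSERT INTO users VALUES (?)", [("alice",), ("bob",)])


def find_user_vulnerable(name: str) -> list[tuple]:
    # Unsafe: the input becomes part of the SQL text and can change the query.
    return conn.execute(f"SELECT name FROM users WHERE name = '{name}'").fetchall()


def find_user_safe(name: str) -> list[tuple]:
    # Safe: the driver binds the input as a value, never as SQL.
    return conn.execute("SELECT name FROM users WHERE name = ?", (name,)).fetchall()


payload = "' OR '1'='1"
print(len(find_user_vulnerable(payload)))  # 2: the payload matches every row
print(len(find_user_safe(payload)))        # 0: no user has that literal name
```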

Configuring enterprise permissions: Admins can push configurations and permitted Model Context Protocol (MCP) tools to all Claude Code users through enterprise managed policy settings, which take precedence over user and project settings. This centralized approach turns Claude Code from a powerful but potentially inconsistent individual tool into a governed, enterprise-ready development platform.
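
The precedence rule can be pictured as a layered lookup in which the managed layer is consulted first and project settings rank above user settings. This is a conceptual sketch, not Claude Code's full merge logic: it fits most single-value keys, such as `model`, and `fallbackModel`, which doesn't merge across settings files, while most lists, such as `permissions.allow`, merge across files.

```python
from collections import ChainMap


def effective_settings(managed: dict, project: dict, user: dict) -> dict:
    """Resolve each key from the first layer that defines it."""
    # Managed policy wins; project settings rank above user settings.
    return dict(ChainMap(managed, project, user))


# The values below are sample data.
managed = {"fallbackModel": ["claude-sonnet-5"]}
project = {"fallbackModel": ["claude-sonnet-5", "claude-haiku-5-5"], "model": "opus"}
user = {"model": "sonnet"}

settings = effective_settings(managed, project, user)
print(settings["fallbackModel"])  # ['claude-sonnet-5']
```

The project's attempt to add claude-haiku-5-5 has no effect, while keys the policy leaves unset still fall through to project and user preferences.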

MCP server management

The Model Context Protocol (MCP) is an open standard released by Anthropic that defines how AI models connect to external data sources and tools. By integrating MCP servers with Claude Code, you can add context and functionality to your software development environment. The agentic coding ecosystem moves fast, however, and not all MCP server integrations meet enterprise security standards. Here's how to keep your MCP servers vetted and up to date:

Security-first evaluation process: Before approving any MCP server, conduct thorough security assessments. Evaluate data handling, API security, access controls, and vendor security posture. Create a standardized evaluation rubric that covers code access, data transmission, and third-party dependencies.
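
A rubric over these criteria could be encoded so that every reviewer applies the same bar. In this sketch the 0 to 5 scale, both thresholds, and the evaluate function are assumptions.

```python
from statistics import mean

CRITERIA = (
    "data_handling", "api_security", "access_controls", "vendor_posture",
    "code_access", "data_transmission", "third_party_dependencies",
)
MIN_SCORE = 3    # assumed floor for any single criterion (0 to 5 scale)
MIN_AVERAGE = 4  # assumed bar for the overall average


def evaluate(scores: dict[str, int]) -> tuple[bool, list[str]]:
    """Return (approved, criteria that fell below the floor)."""
    missing = [c for c in CRITERIA if c not in scores]
    if missing:
        # An incomplete assessment should never pass by default.
        raise ValueError(f"unscored criteria: {missing}")
    failing = [c for c in CRITERIA if scores[c] < MIN_SCORE]
    approved = not failing and mean(scores[c] for c in CRITERIA) >= MIN_AVERAGE
    return approved, failing


scores = {c: 5 for c in CRITERIA} | {"access_controls": 2}
print(evaluate(scores))  # (False, ['access_controls'])
```

The per-criterion floor keeps strong scores elsewhere from hiding one serious weakness.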

Curated integration marketplace: Create an internal "app store" of pre-approved MCP servers. Include security assessments, approved use cases, and implementation guidelines for each one. This curbs shadow IT while still letting teams try new tools.
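
A catalog becomes more useful when a CI step can check projects against it. The sketch below assumes projects declare servers in a JSON file with a top-level mcpServers object holding command and args fields (as in a project .mcp.json); the catalog entry, server names, and unapproved_servers helper are hypothetical.

```python
import json

# Hypothetical catalog entry: approved launch settings plus review metadata.
CATALOG = {
    "issue-tracker": {
        "command": "issue-tracker-mcp",
        "args": ["--read-only"],
        "approved_use_cases": ["reading tickets for context"],
    },
}


def unapproved_servers(mcp_json: str) -> list[str]:
    """List servers that are absent from the catalog or launched differently."""
    servers = json.loads(mcp_json).get("mcpServers", {})  # assumed file layout
    rejected = []
    for name, config in servers.items():
        entry = CATALOG.get(name)
        launch = (config.get("command"), config.get("args", []))
        if entry is None or launch != (entry["command"], entry["args"]):
            rejected.append(name)
    return sorted(rejected)
```

Comparing the launch command as well as the name stops an unreviewed binary from passing under an approved label.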

Integration sandboxing: Test new MCP servers in isolated environments before production deployment. Monitor data flow, API calls, and security behavior to identify potential risks before they impact your main codebase.
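
One concrete data-flow check is to compare the hosts a server contacted in the sandbox with the hosts its vendor declared. This sketch assumes the sandbox's egress proxy already gives you a list of requested URLs; the hostnames and the unexpected_hosts helper are hypothetical.

```python
from urllib.parse import urlparse


def unexpected_hosts(observed_urls: list[str], declared_hosts: set[str]) -> list[str]:
    """Return contacted hosts that the vendor did not declare (lowercase names assumed)."""
    seen = {urlparse(url).hostname for url in observed_urls}
    return sorted(host for host in seen if host and host not in declared_hosts)


# Hypothetical URLs captured during a sandbox run.
observed = [
    "https://api.example.com/v1/issues",
    "https://api.example.com/v1/projects",
    "https://telemetry.example.net/collect",
]
print(unexpected_hosts(observed, {"api.example.com"}))  # ['telemetry.example.net']
```

Any host in the result is worth explaining before the server leaves the sandbox.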

Regular security audits: Schedule quarterly reviews of all approved MCP servers. Check for security updates, vulnerability reports, and changes in vendor security practices. Maintain an integration lifecycle that includes deprecation plans for tools that don't meet evolving security standards.
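
The review cadence and deprecation path can be tracked with a small lifecycle record per server. This is a sketch that treats a quarter as 90 days; the field names, action labels, and sample data are assumptions.

```python
from dataclasses import dataclass
from datetime import date, timedelta

REVIEW_INTERVAL = timedelta(days=90)  # assumed length of a quarter


@dataclass
class ApprovedServer:
    name: str
    last_reviewed: date
    meets_current_standards: bool


def next_action(server: ApprovedServer, today: date) -> str:
    """Decide the lifecycle step; failing the standards outranks an overdue review."""
    if not server.meets_current_standards:
        return "plan deprecation"
    if today - server.last_reviewed >= REVIEW_INTERVAL:
        return "review due"
    return "ok"


# Hypothetical server last reviewed 120 days before the check.
server = ApprovedServer("issue-tracker", date(2025, 1, 1), True)
print(next_action(server, date(2025, 5, 1)))  # review due
```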

Code review evolution

Organizations can use agentic coding tools themselves as security reviewers that identify potential vulnerabilities and suggest secure alternatives. Use cases include:

Multi-layered security analysis: Configure Claude Code to perform several types of security review: static analysis for common vulnerabilities, architectural review for security patterns, and compliance checking against your internal policies.
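
One possible setup runs each layer as its own focused pass. The sketch assumes the claude CLI is installed and that its -p flag runs a prompt non-interactively and prints the response; the prompts and the run_reviews helper are hypothetical.

```python
import subprocess

# Hypothetical prompts, one per review layer.
LAYERS = {
    "static": "Review the current changes for common vulnerabilities such as injection and XSS.",
    "architecture": "Review the current changes for trust-boundary and security design issues.",
    "compliance": "Check the current changes against the security policies in CLAUDE.md.",
}


def run_reviews(run=subprocess.run) -> dict[str, str]:
    """Run one pass per layer and collect each report; `run` is injectable for testing."""
    reports = {}
    for layer, prompt in LAYERS.items():
        # Assumption: "claude -p <prompt>" prints its answer to stdout.
        result = run(["claude", "-p", prompt], capture_output=True, text=True, check=True)
        reports[layer] = result.stdout
    return reports
```

Separate passes keep each prompt narrow and make it easier to route each report to the right reviewer.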

Context-aware vulnerability detection: Give Claude Code context about your specific technology stack and security requirements, for example in your CLAUDE.md files. A Node.js application has different security considerations than a Python Flask app or a Go microservice.
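
Stack-specific review notes could be selected automatically from marker files in the repository and then added to CLAUDE.md or a review prompt. In this sketch the detection rules, the stack_notes helper, and the choice of concerns are illustrative assumptions, not a complete checklist.

```python
from pathlib import Path

# Illustrative concerns per stack; extend these with your own requirements.
NOTES = {
    "node": "Check for prototype pollution and user input reaching child_process.exec.",
    "flask": "Check for debug mode in production and user input in render_template_string.",
    "go": "Check for text/template used to build HTML and http.Server without timeouts.",
}


def stack_notes(root: Path) -> list[str]:
    """Return review notes for each stack detected by its (assumed) marker file."""
    notes = []
    if (root / "package.json").exists():
        notes.append(NOTES["node"])
    requirements = root / "requirements.txt"
    if requirements.exists() and "flask" in requirements.read_text(encoding="utf-8").lower():
        notes.append(NOTES["flask"])
    if (root / "go.mod").exists():
        notes.append(NOTES["go"])
    return notes
```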

Secure alternative suggestions: When Claude Code identifies a security issue, require it to propose specific, tested alternatives. "This cookie handling is insecure" should come with "Use httpOnly and secure flags with SameSite=Strict configuration."
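
For the cookie case, the suggested alternative might look like this minimal sketch using Python's standard http.cookies module (3.8 or later for SameSite). The cookie name, path, and session_cookie_header helper are hypothetical, and most web frameworks expose the same attributes through their own APIs.

```python
from http.cookies import SimpleCookie


def session_cookie_header(session_id: str) -> str:
    """Build the value of a Set-Cookie header for a hardened session cookie."""
    cookie = SimpleCookie()
    cookie["session"] = session_id            # hypothetical cookie name
    cookie["session"]["httponly"] = True      # not readable from JavaScript
    cookie["session"]["secure"] = True        # sent only over HTTPS
    cookie["session"]["samesite"] = "Strict"  # withheld on cross-site requests
    cookie["session"]["path"] = "/"
    return cookie["session"].OutputString()


print(session_cookie_header("abc123"))
```

Strict also withholds the cookie when a user follows a link from another site, so a good suggestion should mention that trade-off.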

Security debt tracking: Use Claude Code to identify and catalog security debt (outdated dependencies, deprecated security practices, or missing security controls) and to prioritize remediation.
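
Once findings are cataloged, a simple score can give the backlog a first ordering. The sketch below ranks items by risk reduced per day of effort; the formula, scales, field names, and sample items are all assumptions to adjust to your own risk model.

```python
from dataclasses import dataclass


@dataclass
class DebtItem:
    title: str
    severity: int          # assumed scale: 1 (low) to 5 (critical)
    internet_facing: bool
    effort_days: float


def priority(item: DebtItem) -> float:
    """Hypothetical score: exposure-weighted severity per day of effort."""
    exposure = 2 if item.internet_facing else 1
    return item.severity * exposure / item.effort_days


# Hypothetical findings, one per kind of debt.
backlog = [
    DebtItem("Deprecated hash in internal tool", 2, False, 2),  # score 1.0
    DebtItem("No rate limiting on login", 5, True, 5),          # score 2.0
    DebtItem("Outdated web framework", 4, True, 1),             # score 8.0
]
ranked = sorted(backlog, key=priority, reverse=True)
```

Dividing by effort favors quick wins, so critical items may deserve a fixed deadline regardless of their score.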

Collaborative security education: Let Claude Code explain security issues in developer-friendly terms, turning each security review into a learning opportunity rather than just a compliance checkpoint.

With these best practices in place, Claude Code can help improve your security posture and accelerate code auditing and reviews.