Chapter 02

What is agentic coding?

Agentic coding tools represent a leap beyond traditional AI code generation. These AI systems act as autonomous coding agents: they understand context, plan an approach, and execute entire coding tasks with minimal human oversight. Agentic coding tools can:

Modernize legacy codebases

Teams across industries can more easily migrate systems built on COBOL, SAS, and other legacy technologies to modern backends, turning multi-year projects into months-long initiatives.

Accelerate onboarding

New engineers can explore and understand complex codebases by asking the agent questions about architecture, dependencies, and implementation details.

Automate incident response

Site reliability engineering (SRE) and DevOps teams can build custom agents that automatically triage and resolve on-call incidents.

Enable non-technical contributors

Product managers can write requirements informed by actual codebase constraints, while designers can turn Figma mockups into functional prototypes.
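
One common way to picture the cycle behind these use cases (understand context, plan, execute) is a loop in which the agent picks an action, observes the result, and decides what to do next. The code below is a minimal sketch of that loop, not how any particular product works. Every name in it (`Action`, `run_agent`, the three tools, `calc.py`, `max_steps`) is hypothetical, the workspace is an in-memory dictionary, and a hand-written `scripted_policy` stands in for the language model that would normally make the decisions.

```python
from dataclasses import dataclass, field


@dataclass
class Action:
    """Hypothetical record of one tool call chosen by the agent."""
    tool: str
    args: dict = field(default_factory=dict)


def run_agent(task, policy, tools, max_steps=10):
    """Plan, act, and observe until the policy reports it is done."""
    history = []  # Context so far, as (action, observation) pairs.
    for _ in range(max_steps):
        action = policy(task, history)  # Plan the next step from the context.
        if action.tool == "done":
            return history
        try:
            observation = tools[action.tool](**action.args)  # Execute it.
        except Exception as exc:
            # Tool failures become context instead of crashing the loop.
            observation = f"error: {exc}"
        history.append((action, observation))
    raise RuntimeError("step budget exhausted; escalate to a human")


# Assumption: a toy in-memory "repository" holding one buggy file.
workspace = {"calc.py": "def add(a, b):\n    return a - b\n"}


def read_file(path):
    return workspace[path]


def write_file(path, content):
    workspace[path] = content
    return "written"


def run_tests():
    # Illustration only: agent-edited code should run in a sandbox, not exec().
    namespace = {}
    exec(workspace["calc.py"], namespace)
    return "pass" if namespace["add"](2, 3) == 5 else "fail"


def scripted_policy(task, history):
    """Hypothetical stand-in for a model; ignores task and knows only this bug."""
    if not history:
        return Action("run_tests")
    last, observation = history[-1]
    if last.tool == "run_tests":
        if observation == "pass":
            return Action("done")
        return Action("read_file", {"path": "calc.py"})
    if last.tool == "read_file":
        fixed = observation.replace("a - b", "a + b")
        return Action("write_file", {"path": "calc.py", "content": fixed})
    return Action("run_tests")  # Re-check the result after an edit.


tools = {"read_file": read_file, "write_file": write_file, "run_tests": run_tests}
history = run_agent("make the tests pass", scripted_policy, tools)
print([action.tool for action, _ in history])
# ['run_tests', 'read_file', 'write_file', 'run_tests']
```

In this sketch, the agent checks its own edit by rerunning the tests rather than emitting code once and stopping, and the step budget marks the point where a human takes over. Swapping in different tools would, in principle, point the same loop at a migration, a codebase question, or an incident.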

These use cases only scratch the surface of what's possible. Check out our article on how Anthropic teams use Claude Code for more examples.